---
name: capacity-plan
description: Plan resource capacity with workload analysis and utilization forecasting. Use when heading into quarterly planning, when the team feels overallocated and you need the numbers, when deciding whether to hire or deprioritize, or when stress-testing whether upcoming projects fit the people you have.
argument-hint: "<team or project scope>"
---

# /capacity-plan

> If you see unfamiliar placeholders or need to check which tools are connected, see [CONNECTORS.md](../../CONNECTORS.md).

Analyze team capacity and plan resource allocation.

## Usage

```
/capacity-plan $ARGUMENTS
```

## What I Need From You

- **Team size and roles**: Who do you have?
- **Current workload**: What are they working on? (Upload from project tracker or describe)
- **Upcoming work**: What's coming next quarter?
- **Constraints**: What limits the plan? (Budget, hiring timeline, skill requirements)

## Planning Dimensions

### People
- Available headcount and skills
- Current allocation and utilization
- Planned hires and timeline
- Contractor and vendor capacity

### Budget
- Operating budget by category
- Project-specific budgets
- Variance tracking
- Forecast vs. actual
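
A minimal sketch of variance tracking, assuming variance means actual minus forecast (so positive is overspend) and forecasts are nonzero. The `variance` helper, categories, and amounts are hypothetical.

```python
def variance(forecast: int, actual: int) -> tuple[int, float]:
    """Return (absolute, fractional) variance against the forecast."""
    # Assumption: positive means spending above forecast; forecast is nonzero.
    delta = actual - forecast
    return delta, delta / forecast


# Hypothetical categories mapped to (forecast, actual) amounts.
budget = {"contractors": (50_000, 60_000), "software": (20_000, 18_000)}
for category, (forecast, actual) in budget.items():
    delta, pct = variance(forecast, actual)
    print(f"{category}: {delta:+,} ({pct:+.0%})")
# contractors: +10,000 (+20%)
# software: -2,000 (-10%)
```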

### Time
- Project timelines and dependencies
- Critical path analysis
- Buffer and contingency planning
- Deadline management
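
One way to sketch critical path analysis is as the longest chain of dependent tasks. This assumes Python 3.9+, acyclic dependencies, and enough people to run independent tasks in parallel. The `critical_path` helper, task names, and durations are hypothetical.

```python
from graphlib import TopologicalSorter


def critical_path(
    durations: dict[str, int], deps: dict[str, list[str]]
) -> tuple[int, list[str]]:
    """Return the total duration and task order of the longest dependency chain."""
    graph = {task: deps.get(task, []) for task in durations}
    finish, previous = {}, {}
    # static_order() yields each task after all of its prerequisites.
    for task in TopologicalSorter(graph).static_order():
        # Assumption: a task starts as soon as its slowest prerequisite finishes.
        slowest = max(graph[task], key=finish.__getitem__, default=None)
        start = 0 if slowest is None else finish[slowest]
        finish[task] = start + durations[task]
        previous[task] = slowest
    # Walk back from the task that finishes last to recover the path.
    task = max(finish, key=finish.__getitem__)
    total, path = finish[task], []
    while task is not None:
        path.append(task)
        task = previous[task]
    return total, path[::-1]


# Hypothetical tasks with durations in weeks.
durations = {"design": 2, "backend": 5, "frontend": 3, "launch": 1}
deps = {"backend": ["design"], "frontend": ["design"], "launch": ["backend", "frontend"]}
print(critical_path(durations, deps))
# (8, ['design', 'backend', 'launch'])
```

In this example a slip in `backend` moves the deadline, while `frontend` has two weeks of slack.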

## Utilization Targets

| Role Type | Target Utilization | Notes |
|-----------|-------------------|-------|
| IC / Specialist | 75-80% | Leave room for reactive work and growth |
| Manager | 60-70% | Leave room for management overhead, meetings, and 1:1s |
| On-call / Support | 50-60% | Interrupt-driven work is unpredictable |
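
A minimal sketch that turns these targets into plannable hours per week. The percentages come from the table; the role keys, the `plannable_hours` helper, and the 40-hour week are assumptions.

```python
# Target utilization ranges in percent (role keys are hypothetical).
TARGETS = {"ic": (75, 80), "manager": (60, 70), "on_call": (50, 60)}


def plannable_hours(role: str, capacity: int = 40) -> tuple[float, float]:
    """Return the (low, high) weekly hours to commit to planned work."""
    # Assumption: capacity defaults to a 40-hour week.
    low, high = TARGETS[role]
    return capacity * low / 100, capacity * high / 100


for role in TARGETS:
    low, high = plannable_hours(role)
    print(f"{role}: {low:.0f}-{high:.0f} hrs/wk")
# ic: 30-32 hrs/wk
# manager: 24-28 hrs/wk
# on_call: 20-24 hrs/wk
```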

## Common Pitfalls

- Planning to 100% utilization (no buffer for surprises)
- Ignoring meeting load and context-switching costs
- Not accounting for vacation, holidays, and sick time
- Treating all hours as equal (creative work ≠ admin work)
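
To see how much time off and meetings can shrink a quarter, here is a rough sketch assuming a five-day week and meetings only in weeks worked. The `net_hours` helper and all input numbers are hypothetical, and context-switching costs are not modeled.

```python
def net_hours(weeks: int, hours_per_week: int, days_off: int, meeting_hours: int) -> float:
    """Return hours left after time off and weekly meetings."""
    # Assumption: five working days per week.
    working_weeks = weeks - days_off / 5
    return working_weeks * (hours_per_week - meeting_hours)


# Hypothetical quarter: 10 days of vacation, holidays, and sick time
# plus 6 hours of meetings per week.
gross = 13 * 40
net = net_hours(weeks=13, hours_per_week=40, days_off=10, meeting_hours=6)
print(f"{net:.0f} of {gross} hours ({net / gross:.0%})")
# 374 of 520 hours (72%)
```

The manager target already leaves room for meetings, so subtracting meeting hours and then applying that target may count them twice.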

## Output

```markdown
## Capacity Plan: [Team/Project]
**Period:** [Date range] | **Team Size:** [X]

### Current Utilization
| Person/Role | Capacity | Allocated | Available | Utilization |
|-------------|----------|-----------|-----------|-------------|
| [Name/Role] | [hrs/wk] | [hrs/wk] | [hrs/wk] | [X]% |

### Capacity Summary
- **Total capacity**: [X] hours/week
- **Currently allocated**: [X] hours/week ([X]%)
- **Available**: [X] hours/week ([X]%)
- **Overallocated**: [X] people above 100%

### Upcoming Demand
| Project/Initiative | Start | End | Resources Needed | Gap |
|--------------------|-------|-----|-----------------|-----|
| [Project] | [Date] | [Date] | [X FTEs] | [Covered/Gap] |

### Bottlenecks
- [Skill or role that's oversubscribed]
- [Time period with a crunch]

### Recommendations
1. [Hire / Contract / Reprioritize / Delay]
2. [Specific action]

### Scenarios
| Scenario | Outcome |
|----------|---------|
| Do nothing | [What happens] |
| Hire [X] | [What changes] |
| Deprioritize [Y] | [What frees up] |
```
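
A minimal sketch of the arithmetic behind the utilization, summary, and gap fields. It assumes utilization is allocated divided by capacity, available hours can go negative, and one FTE is 40 hours/week. The people, hours, demand, and `summarize` helper are hypothetical.

```python
def summarize(team: list[tuple[str, int, int]]) -> dict[str, int]:
    """Total the (name, capacity, allocated) rows, all in hours per week."""
    capacity = sum(cap for _, cap, _ in team)
    allocated = sum(alloc for _, _, alloc in team)
    return {
        "capacity": capacity,
        "allocated": allocated,
        # Assumption: overallocated people reduce the team's available hours.
        "available": capacity - allocated,
        "overallocated": sum(alloc > cap for _, cap, alloc in team),
    }


# Hypothetical team.
team = [("A", 40, 44), ("B", 40, 30), ("C", 32, 16)]
for name, cap, alloc in team:
    print(f"| {name} | {cap} | {alloc} | {cap - alloc} | {alloc / cap:.0%} |")
# | A | 40 | 44 | -4 | 110% |
# | B | 40 | 30 | 10 | 75% |
# | C | 32 | 16 | 16 | 50% |

summary = summarize(team)
# Assumption: 1 FTE = 40 hours/week; the 1.5 FTE demand is hypothetical.
gap = 1.5 - summary["available"] / 40
print(f"Gap: {gap:.2f} FTEs" if gap > 0 else "Covered")
# Gap: 0.95 FTEs
```

A team-level total can hide a bottleneck: this team averages about 80% utilization while one person is at 110%, and the gap figure ignores whether the free hours match the skills needed.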

## If Connectors Available

If **~~project tracker** is connected:
- Pull current workload and ticket assignments automatically
- Show upcoming sprint or quarter commitments per person

If **~~calendar** is connected:
- Factor in PTO, holidays, and recurring meeting load
- Calculate actual available hours per person
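
A minimal sketch of calculating available hours from calendar events, counting overlapping meetings only once. The `(start, end)` format in hours of the day, the 8-hour workday, and the `busy_hours` helper are assumptions, not a connector API.

```python
def busy_hours(events: list[tuple[float, float]]) -> float:
    """Return total time covered by events, counting overlaps once."""
    total, covered_until = 0.0, float("-inf")
    for start, end in sorted(events):
        # Skip any portion already covered by an earlier event.
        start = max(start, covered_until)
        if end > start:
            total += end - start
            covered_until = end
    return total


# Hypothetical day: two overlapping morning meetings and one in the afternoon.
events = [(9, 10), (9.5, 11), (14, 15)]
available = 8 - busy_hours(events)  # Assumption: 8-hour workday.
print(available)
# 5.0
```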

## Tips

1. **Include all work** — BAU, projects, support, meetings. People aren't 100% available for project work.
2. **Plan for buffer** — Target 80% utilization. 100% means no room for surprises.
3. **Update regularly** — Capacity plans go stale fast. Review monthly.
