---
name: change-request
description: Create a change management request with an impact analysis and rollback plan. Use when proposing a system or process change that needs approval, preparing a change record for change advisory board (CAB) review, documenting risk and rollback steps before a deployment, or planning stakeholder communications for a rollout.
argument-hint: "<change description>"
---

# /change-request

> If you see unfamiliar placeholders or need to check which tools are connected, see [CONNECTORS.md](../../CONNECTORS.md).

Create a structured change request with an impact analysis, a risk assessment, and a rollback plan.

## Usage

```
/change-request $ARGUMENTS
```

## Change Management Framework

Apply the assess-plan-execute-sustain framework when building the request:

### 1. Assess
- What is changing?
- Who is affected?
- How significant is the change? (Low / Medium / High)
- What resistance should we expect?
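
One way to keep the Low / Medium / High rating consistent is to derive it from the per-area ratings in the request's Impact Analysis table. This is a minimal sketch, assuming a "worst area wins" rule; the rule, the numeric ranks, the `significance` helper, and the sample ratings are all hypothetical, and your organization may weigh areas differently.

```python
# Assumption: ranks are illustrative. "Med" and "Medium" are treated as the same level.
RANK = {"None": 0, "Low": 1, "Med": 2, "Medium": 2, "High": 3}

# Index is the highest rank seen; a change with no impact still rates "Low".
SIGNIFICANCE = ["Low", "Low", "Medium", "High"]


def significance(impacts: dict[str, str]) -> str:
    """Hypothetical helper: rate the change by its most affected area."""
    worst = max((RANK[level] for level in impacts.values()), default=0)
    return SIGNIFICANCE[worst]


# Hypothetical ratings for the four Impact Analysis areas.
impacts = {"Users": "High", "Systems": "Med", "Processes": "Low", "Cost": "None"}
print(significance(impacts))  # High
```

Taking the maximum rather than an average stops one severe impact from being diluted by several mild ones.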

### 2. Plan
- Communication plan (who, what, when, how)
- Training plan (what skills are needed, how to deliver)
- Support plan (help desk, champions, FAQs)
- Timeline with milestones

### 3. Execute
- Announce and explain the "why"
- Train and support
- Monitor adoption
- Address resistance

### 4. Sustain
- Measure adoption and effectiveness
- Reinforce new behaviors
- Address lingering issues
- Document lessons learned
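
Measuring adoption needs a defined denominator: the people identified as affected during Assess. The sketch below shows one possible calculation, assuming you can list both the affected users and the users already on the new process; `adoption_rate`, `holdouts`, and the sample names are hypothetical.

```python
def adoption_rate(affected: set[str], adopted: set[str]) -> float:
    """Hypothetical helper: share of affected users who have adopted the change."""
    if not affected:
        raise ValueError("the affected group must not be empty")
    # Intersect so adopters outside the affected group do not inflate the rate.
    return len(affected & adopted) / len(affected)


def holdouts(affected: set[str], adopted: set[str]) -> list[str]:
    """Hypothetical helper: affected users who have not adopted yet, sorted by name."""
    return sorted(affected - adopted)


# Assumption: sample data for illustration only.
affected = {"ana", "ben", "cho", "dev"}
adopted = {"ana", "cho", "dev", "eli"}
print(adoption_rate(affected, adopted))  # 0.75
print(holdouts(affected, adopted))  # ['ben']
```

The holdout list is a reasonable starting point for follow-up on lingering issues.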

## Communication Principles

- Explain the **why** before the **what**
- Communicate early and often
- Use multiple channels
- Acknowledge what's being lost, not just what's being gained
- Provide a clear path for questions and concerns

## Output

```markdown
## Change Request: [Title]
**Requester:** [Name] | **Date:** [Date] | **Priority:** [Critical/High/Medium/Low]
**Status:** [Draft/Pending Approval/Approved/In Progress/Complete]

### Description
[What is changing and why]

### Business Justification
[Why this change is needed: cost savings, compliance, efficiency, risk reduction]

### Impact Analysis
| Area | Impact | Details |
|------|--------|---------|
| Users | [High/Med/Low/None] | [Who is affected and how] |
| Systems | [High/Med/Low/None] | [What systems are affected] |
| Processes | [High/Med/Low/None] | [What workflows change] |
| Cost | [High/Med/Low/None] | [Budget impact] |

### Risk Assessment
| Risk | Likelihood | Impact | Mitigation |
|------|-----------|--------|------------|
| [Risk] | [H/M/L] | [H/M/L] | [How to mitigate] |

### Implementation Plan
| Step | Owner | Timeline | Dependencies |
|------|-------|----------|--------------|
| [Step] | [Person] | [Date] | [What it depends on] |

### Communication Plan
| Audience | Message | Channel | Timing |
|----------|---------|---------|--------|
| [Who] | [What to tell them] | [How] | [When] |

### Rollback Plan
[Step-by-step plan to reverse the change if needed]
- Trigger: [When to roll back]
- Steps: [How to roll back]
- Verification: [How to confirm rollback worked]

### Approvals Required
| Approver | Role | Status |
|----------|------|--------|
| [Name] | [Role] | Pending |
```
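
The Risk Assessment table is easier to review when the most serious risks come first. This is a minimal sketch, assuming a simple likelihood-times-impact score with weights L=1, M=2, H=3; the weights, the `Risk` class, `risk_rows`, and the sample risks are hypothetical rather than part of the template.

```python
from dataclasses import dataclass

# Assumption: illustrative weights for the H/M/L ratings.
WEIGHT = {"L": 1, "M": 2, "H": 3}


@dataclass(frozen=True)
class Risk:
    """Hypothetical record matching one Risk Assessment row."""

    name: str
    likelihood: str
    impact: str
    mitigation: str

    @property
    def score(self) -> int:
        return WEIGHT[self.likelihood] * WEIGHT[self.impact]


def risk_rows(risks: list[Risk]) -> list[str]:
    """Render Markdown table rows, highest score first; ties keep input order."""
    ranked = sorted(risks, key=lambda r: r.score, reverse=True)
    return [
        f"| {r.name} | {r.likelihood} | {r.impact} | {r.mitigation} |"
        for r in ranked
    ]


# Hypothetical sample risks.
risks = [
    Risk("Help desk overload", "M", "L", "Publish FAQs"),
    Risk("Data loss in migration", "L", "H", "Verify backups first"),
    Risk("Low adoption", "H", "M", "Recruit champions"),
]
print("\n".join(risk_rows(risks)))
```

The score only orders the rows. A low-likelihood, high-impact risk may still deserve the most detailed mitigation.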

## If Connectors Available

If **~~ITSM** is connected:
- Create the change request ticket automatically
- Pull the change advisory board (CAB) schedule and approval workflows

If **~~project tracker** is connected:
- Link to related implementation tasks and dependencies
- Track change progress against milestones
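
Once tasks and their dependencies are known, a topological sort gives a valid order for the Implementation Plan. The sketch below assumes the tracker data has already been reduced to a plain mapping from each step to its prerequisites; it calls no tracker API, and `plan_order`, `ready_steps`, and the step names are hypothetical. It needs Python 3.9 or later for `graphlib`.

```python
from graphlib import TopologicalSorter


def plan_order(deps: dict[str, set[str]]) -> list[str]:
    """Order steps so prerequisites come first; raises CycleError on a loop."""
    return list(TopologicalSorter(deps).static_order())


def ready_steps(deps: dict[str, set[str]], done: set[str]) -> list[str]:
    """Unfinished steps whose prerequisites are all complete."""
    return sorted(s for s, needs in deps.items() if s not in done and needs <= done)


# Assumption: hypothetical steps, each mapped to the steps it depends on.
deps = {
    "verify": {"migrate"},
    "migrate": {"train"},
    "train": {"announce"},
    "announce": set(),
}
print(plan_order(deps))  # ['announce', 'train', 'migrate', 'verify']
print(ready_steps(deps, {"announce"}))  # ['train']
```

A cycle error means two or more steps wait on each other, which is worth fixing before the request goes to approval.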

If **~~chat** is connected:
- Draft stakeholder notifications for the communication plan
- Post change updates to the relevant team channels
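
A notification draft can build the communication principles into its layout: the why comes before the what, the loss is acknowledged, and there is a path for questions. This is a minimal sketch that only produces text and posts nothing; `draft_notification`, its parameters, the labels, and the sample values are hypothetical.

```python
def draft_notification(
    audience: str, why: str, what: str, losing: str, when: str, contact: str
) -> str:
    """Hypothetical helper: build a message that explains the why before the what."""
    lines = [
        f"To: {audience}",
        f"Why: {why}",
        f"What is changing: {what}",
        f"What goes away: {losing}",  # acknowledge the loss, not just the gain
        f"When: {when}",
        f"Questions: {contact}",  # clear path for questions and concerns
    ]
    return "\n".join(lines)


# Assumption: every value below is sample content for illustration.
message = draft_notification(
    audience="Billing team",
    why="The current invoicing tool is being retired",
    what="Invoices move to the new tool",
    losing="Saved report templates",
    when="Next Monday",
    contact="The help desk",
)
print(message)
```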

## Tips

1. **Be specific about impact:** "Everyone" is not an impact assessment; "200 users in the billing team" is.
2. **Always have a rollback plan:** Even if you're confident the change will succeed, plan for failure.
3. **Communicate early:** Surprises create resistance; previews create buy-in.
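
The first two tips can be checked mechanically before a request is submitted. This is a rough sketch, assuming the draft is held as a dictionary and that "contains a number" is a usable proxy for a specific impact statement; `review_draft`, the dictionary keys, and the sample draft are hypothetical.

```python
import re

# The three fields listed under Rollback Plan in the template.
ROLLBACK_FIELDS = ("trigger", "steps", "verification")


def review_draft(draft: dict) -> list[str]:
    """Hypothetical helper: list gaps to fix before requesting approval."""
    problems = []
    # Assumption: a specific impact statement includes at least one digit.
    if not re.search(r"\d", draft.get("users_affected", "")):
        problems.append("impact: give a count of affected users")
    rollback = draft.get("rollback", {})
    for field in ROLLBACK_FIELDS:
        if not rollback.get(field, "").strip():
            problems.append(f"rollback: missing {field}")
    return problems


# Hypothetical draft with a vague impact and no rollback verification.
draft = {
    "users_affected": "Everyone",
    "rollback": {"trigger": "Invoices fail to send", "steps": "Restore the old tool"},
}
for problem in review_draft(draft):
    print(problem)
```

A check like this catches blanks and vague wording, but a reviewer still has to judge whether the rollback steps would work.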
