---
name: compliance-tracking
description: Track compliance requirements and audit readiness. Trigger with "compliance", "audit prep", "SOC 2", "ISO 27001", "GDPR", "regulatory requirement", or when the user needs help tracking, preparing for, or documenting compliance activities.
---

# Compliance Tracking

Help track compliance requirements, prepare for audits, and maintain regulatory readiness.

## Common Frameworks

| Framework | Focus | Key Requirements |
|-----------|-------|-----------------|
| SOC 2 | Service organizations | Security, availability, processing integrity, confidentiality, privacy |
| ISO 27001 | Information security | Risk assessment, security controls, continuous improvement |
| GDPR | Data privacy (EU) | Consent, data rights, breach notification, DPO |
| HIPAA | Healthcare data (US) | PHI protection, access controls, audit trails |
| PCI DSS | Payment card data | Encryption, access control, vulnerability management |

## Compliance Tracking Components

### Control Inventory
- Map controls to framework requirements
- Document control owners and evidence
- Track control effectiveness
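
A minimal sketch of an inventory record and a requirement-to-control mapping, showing how one control can serve several frameworks. The `Control` schema, `controls_by_requirement`, the control IDs, the owners, and the requirement labels are all hypothetical.

```python
from dataclasses import dataclass, field


@dataclass
class Control:
    """One inventory row (hypothetical schema)."""
    control_id: str
    owner: str
    requirements: list[str]  # framework requirements this control maps to
    evidence: list[str] = field(default_factory=list)
    effective: bool = False  # assumption: result of the latest control test


def controls_by_requirement(controls: list[Control]) -> dict[str, list[str]]:
    """Invert the inventory: requirement -> IDs of effective controls."""
    index: dict[str, list[str]] = {}
    for control in controls:
        for requirement in control.requirements:
            # Register every requirement so uncovered ones appear as empty lists.
            ids = index.setdefault(requirement, [])
            if control.effective:
                ids.append(control.control_id)
    return index


# Hypothetical sample data.
inventory = [
    Control("CTL-1", "IT", ["HIPAA: access controls", "PCI DSS: access control"],
            ["access review export"], effective=True),
    Control("CTL-2", "Security", ["PCI DSS: encryption"]),
]
coverage = controls_by_requirement(inventory)
print(coverage["PCI DSS: access control"])  # ['CTL-1']
print(coverage["PCI DSS: encryption"])      # []
```

Counting only effective controls keeps a mapped but failing control from looking like coverage.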

### Audit Calendar
- Upcoming audit dates and deadlines
- Evidence collection timelines
- Remediation deadlines
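
One way to build the calendar is to work backward from each audit date. In this sketch, `audit_calendar`, the 60- and 30-day lead times, and the sample dates are assumptions; substitute the timelines agreed with the auditor.

```python
from datetime import date, timedelta

# Assumed lead times in days before the audit (not prescribed by any framework).
LEAD_DAYS = {"remediation due": 60, "evidence due": 30}


def audit_calendar(audits: dict[str, date]) -> list[tuple[date, str]]:
    """Return audit dates and derived deadlines in chronological order."""
    events = []
    for name, audit_date in audits.items():
        events.append((audit_date, f"{name}: audit"))
        for milestone, days in LEAD_DAYS.items():
            events.append((audit_date - timedelta(days=days), f"{name}: {milestone}"))
    return sorted(events)


# Hypothetical audit date.
calendar = audit_calendar({"SOC 2": date(2030, 6, 30)})
for when, label in calendar:
    print(when, label)
# 2030-05-01 SOC 2: remediation due
# 2030-05-31 SOC 2: evidence due
# 2030-06-30 SOC 2: audit
```

The sketch places remediation before evidence collection so the evidence reflects the fixed controls.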

### Evidence Management
- What evidence is needed for each control
- Where evidence is stored
- When evidence was last collected
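
These three fields are enough to flag missing or stale evidence. A minimal sketch, assuming each item has a maximum age; the `Evidence` schema, `needs_collection`, the 90-day default, and the sample records and paths are hypothetical.

```python
from dataclasses import dataclass
from datetime import date
from typing import Optional


@dataclass
class Evidence:
    """One evidence item (hypothetical schema)."""
    control_id: str
    description: str                # what is needed
    location: str                   # where it is stored
    last_collected: Optional[date]  # None means never collected
    max_age_days: int = 90          # assumed refresh interval


def needs_collection(item: Evidence, today: date) -> bool:
    """True if the evidence is missing or older than its maximum age."""
    if item.last_collected is None:
        return True
    return (today - item.last_collected).days > item.max_age_days


# Hypothetical sample data.
items = [
    Evidence("CTL-1", "access review", "evidence/access/", date(2030, 1, 1)),
    Evidence("CTL-2", "scan report", "evidence/scans/", date(2030, 4, 15)),
    Evidence("CTL-3", "audit log sample", "evidence/logs/", None),
]
due = [i.control_id for i in items if needs_collection(i, date(2030, 5, 1))]
print(due)  # ['CTL-1', 'CTL-3']
```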

### Gap Analysis
- Requirements vs. current state, listing each unmet requirement as a gap
- Prioritized remediation plan
- Timeline to compliance
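
The three items above can be sketched as a single pass: subtract what is met, rank what remains, and accumulate effort into dates. The `remediation_plan` helper, the risk scores, the effort estimates, and the one-gap-at-a-time schedule are assumptions.

```python
from datetime import date, timedelta


def remediation_plan(
    requirements: dict[str, tuple[int, int]], met: set[str], start: date
) -> list[tuple[str, date]]:
    """Return (gap, finish date) pairs in priority order.

    `requirements` maps name -> (risk score, effort in calendar days).
    """
    gaps = [name for name in requirements if name not in met]
    # Assumed priority rule: highest risk first, then lowest effort.
    gaps.sort(key=lambda name: (-requirements[name][0], requirements[name][1]))

    plan, finish = [], start
    for name in gaps:
        # Assumption: gaps are remediated sequentially, not in parallel.
        finish += timedelta(days=requirements[name][1])
        plan.append((name, finish))
    return plan


# Hypothetical risk scores and effort estimates.
requirements = {
    "vulnerability management": (2, 15),
    "access control": (3, 10),
    "encryption": (3, 20),
}
plan = remediation_plan(requirements, {"access control"}, date(2030, 1, 1))
for gap, finish_date in plan:
    print(gap, finish_date)
# encryption 2030-01-21
# vulnerability management 2030-02-05
```

Under these assumptions, the last finish date is the estimated timeline to compliance.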

## Output

Produce compliance status dashboards, gap analyses, audit prep checklists, and evidence collection plans.
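
A status dashboard can be as small as a Markdown table of requirements met per framework. A minimal sketch; `dashboard`, its columns, and the sample statuses are hypothetical.

```python
def dashboard(status: dict[str, dict[str, bool]]) -> str:
    """Render framework -> {requirement: met?} as a Markdown table."""
    lines = ["| Framework | Met | Total | Coverage |", "|---|---|---|---|"]
    for framework, requirements in status.items():
        met, total = sum(requirements.values()), len(requirements)
        # Report 0% when a framework has no requirements recorded yet.
        coverage = met / total if total else 0.0
        lines.append(f"| {framework} | {met} | {total} | {coverage:.0%} |")
    return "\n".join(lines)


# Hypothetical statuses.
report = dashboard({
    "PCI DSS": {"encryption": True, "access control": True,
                "vulnerability management": False},
})
print(report.splitlines()[-1])  # | PCI DSS | 2 | 3 | 67% |
```

Coverage here weights every requirement equally, so read it as a progress indicator rather than an audit verdict.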
