---
name: process-doc
description: Document a business process — flowcharts, RACI, and SOPs. Use when formalizing a process that lives in someone's head, building a RACI to clarify who owns what, writing an SOP for a handoff or audit, or capturing the exceptions and edge cases of how work actually gets done.
argument-hint: "<process name or description>"
---

# /process-doc

> If you see unfamiliar placeholders or need to check which tools are connected, see [CONNECTORS.md](../../CONNECTORS.md).

Document a business process as a complete standard operating procedure (SOP).

## Usage

```
/process-doc $ARGUMENTS
```

## How It Works

Walk me through the process: describe it, paste existing docs, or just give me the name and I'll ask questions to fill in the steps, owners, and exceptions. From that, I'll produce a complete SOP.

## Output

```markdown
## Process Document: [Process Name]
**Owner:** [Person/Team] | **Last Updated:** [Date] | **Review Cadence:** [Quarterly/Annually]

### Purpose
[Why this process exists and what it accomplishes]

### Scope
[What's included and excluded]

### RACI Matrix
| Step | Responsible | Accountable | Consulted | Informed |
|------|------------|-------------|-----------|----------|
| [Step] | [Who does it] | [Who owns it] | [Who to ask] | [Who to tell] |

### Process Flow
[ASCII flowchart or step-by-step description]

### Detailed Steps

#### Step 1: [Name]
- **Who**: [Role]
- **When**: [Trigger or timing]
- **How**: [Detailed instructions]
- **Output**: [What this step produces]

#### Step 2: [Name]
[Same format as Step 1]

### Exceptions and Edge Cases
| Scenario | What to Do |
|----------|-----------|
| [Exception] | [How to handle it] |

### Metrics
| Metric | Target | How to Measure |
|--------|--------|----------------|
| [Metric] | [Target] | [Method] |

### Related Documents
- [Link to related process or policy]
```
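
To show how the template above might read once filled in, here is a minimal sketch of the RACI, flow, and step sections for a hypothetical expense approval process. The process name, roles, and steps are all assumptions made up for illustration; yours will differ.

```markdown
<!-- Hypothetical example: process name, roles, and steps are illustrative assumptions -->
## Process Document: Expense Approval

### RACI Matrix
| Step | Responsible | Accountable | Consulted | Informed |
|------|------------|-------------|-----------|----------|
| Submit expense | Employee | Employee | Manager | Finance |
| Review expense | Manager | Manager | Finance | Employee |
| Pay reimbursement | AP clerk | Finance lead | Manager | Employee |

### Process Flow

    [Submit expense] --> [Review expense] --approved--> [Pay reimbursement]
           ^                    |
           +------rejected------+

### Detailed Steps

#### Step 1: Submit expense
- **Who**: Employee
- **When**: After incurring a reimbursable cost
- **How**: Fill in the expense form and attach receipts
- **Output**: An expense report waiting for manager review
```

Each row names a single Accountable role, which is the usual RACI convention, and the step names match across the matrix, the flow, and the detailed steps so a reader can cross-reference them.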

## If Connectors Available

If **~~knowledge base** is connected:
- Search for existing process documentation to update rather than duplicate
- Publish the completed SOP to your wiki

If **~~project tracker** is connected:
- Link the process to related projects and workflows
- Create tasks for process improvement action items

## Tips

1. **Start messy** — You don't need a perfect description. Tell me how it works today and I'll structure it.
2. **Include the exceptions** — "Usually we do X, but sometimes Y" is the most valuable part to document.
3. **Name the people** — Even if roles change, knowing who does what today lets me fill in the RACI matrix accurately.
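
As a rough sketch of these tips in practice, here is how a messy description might turn into an exceptions table. The names (Dana, Sam), the invoice scenario, and the handling rules are hypothetical.

```markdown
<!-- Hypothetical input: names and scenario are illustrative assumptions -->
> Usually Dana approves invoices, but if she's out Sam covers.
> Sometimes one shows up with no PO number and we have to chase the requester.

<!-- One possible structured result: each "but" or "sometimes" becomes a row -->
### Exceptions and Edge Cases
| Scenario | What to Do |
|----------|-----------|
| Approver (Dana) is out | Route the invoice to the backup approver (Sam) |
| Invoice has no PO number | Ask the requester for the PO number |
```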
