---
name: process-optimization
description: Analyze and improve business processes. Trigger with "this process is slow", "how can we improve", "streamline this workflow", "too many steps", "bottleneck", or when the user describes an inefficient process they want to fix.
---

# Process Optimization

Analyze existing processes and recommend improvements.

## Analysis Framework

### 1. Map Current State
- Document every step, decision point, and handoff
- Identify who does what and how long each step takes
- Note manual steps, approvals, and waiting times
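
One way to record the current state is as structured data, so that totals can be computed rather than estimated by eye. This is a minimal sketch, assuming a strictly sequential process; the `Step` fields, the `summarize` helper, and the sample numbers are hypothetical.

```python
from dataclasses import dataclass


@dataclass
class Step:
    """One step in the current-state map (hypothetical schema)."""
    name: str
    owner: str
    work_hours: float  # hands-on time
    wait_hours: float  # time queued before the step starts
    manual: bool


def summarize(steps):
    """Total the time, handoffs, and manual steps of a sequential process."""
    work = sum(s.work_hours for s in steps)
    wait = sum(s.wait_hours for s in steps)
    # Assumption: a handoff is any change of owner between consecutive steps.
    handoffs = sum(a.owner != b.owner for a, b in zip(steps, steps[1:]))
    return {
        "elapsed_hours": work + wait,
        "work_hours": work,
        "handoffs": handoffs,
        "manual_steps": sum(s.manual for s in steps),
    }


# Made-up purchase-request process, for illustration only.
current = [
    Step("Submit request", "requester", 0.5, 0.0, True),
    Step("Approve", "manager", 0.5, 24.0, True),
    Step("Enter order", "finance", 1.0, 8.0, True),
    Step("Send order", "finance", 0.5, 0.0, False),
]
print(summarize(current))
# {'elapsed_hours': 34.5, 'work_hours': 2.5, 'handoffs': 2, 'manual_steps': 3}
```

Keeping work time and wait time separate shows where the elapsed time goes: in this sample, 32 of the 34.5 hours are spent waiting.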

### 2. Identify Waste
- **Waiting**: Time spent in queues or waiting for approvals
- **Rework**: Steps that fail and need to be redone
- **Handoffs**: Transfers of work between people or teams, each a potential point of failure or delay
- **Over-processing**: Steps that add no value
- **Manual work**: Tasks that could be automated
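
The five categories above can be applied as a checklist to each step. The rules below are a rough sketch: the field names, the `find_waste` helper, the 10% rework threshold, and the "wait exceeds work" test are all assumptions to adjust for the process at hand.

```python
def find_waste(steps, max_rework_rate=0.1):
    """Return (step name, waste category) pairs using hypothetical rules."""
    findings = []
    previous_owner = None
    for step in steps:
        name = step["name"]
        # Assumption: flag waiting when queue time exceeds hands-on time.
        if step["wait_hours"] > step["work_hours"]:
            findings.append((name, "waiting"))
        # Assumption: flag rework when the redo rate exceeds the threshold.
        if step["rework_rate"] > max_rework_rate:
            findings.append((name, "rework"))
        # A change of owner from the previous step counts as a handoff.
        if previous_owner is not None and step["owner"] != previous_owner:
            findings.append((name, "handoff"))
        if not step["adds_value"]:
            findings.append((name, "over-processing"))
        if step["manual_but_automatable"]:
            findings.append((name, "manual work"))
        previous_owner = step["owner"]
    return findings


# Made-up steps, for illustration only.
steps = [
    {"name": "Submit", "owner": "requester", "work_hours": 0.5,
     "wait_hours": 0.0, "rework_rate": 0.2, "adds_value": True,
     "manual_but_automatable": False},
    {"name": "Approve", "owner": "manager", "work_hours": 0.5,
     "wait_hours": 24.0, "rework_rate": 0.0, "adds_value": True,
     "manual_but_automatable": False},
    {"name": "Re-key data", "owner": "finance", "work_hours": 1.0,
     "wait_hours": 0.0, "rework_rate": 0.0, "adds_value": False,
     "manual_but_automatable": True},
]
for name, category in find_waste(steps):
    print(f"{name}: {category}")
```

A step can fall into several categories at once, so the function returns one pair per finding.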

### 3. Design Future State
- Eliminate unnecessary steps
- Automate manual tasks where feasible
- Reduce handoffs
- Parallelize independent steps
- Add checkpoints that review work while it keeps moving, not gates that halt it until approved
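
To estimate the gain from parallelizing independent steps, compare the sequential total with the longest dependency chain (the critical path). This sketch assumes fixed durations, enough people to run independent steps at the same time, and Python 3.9+ for `graphlib`; the step names, durations, and `critical_path_hours` helper are hypothetical.

```python
from graphlib import TopologicalSorter


def critical_path_hours(durations, depends_on):
    """Elapsed time if every step starts as soon as its dependencies finish."""
    graph = {step: depends_on.get(step, ()) for step in durations}
    finish = {}
    # static_order() yields each step after all of its dependencies.
    for step in TopologicalSorter(graph).static_order():
        start = max((finish[dep] for dep in graph[step]), default=0)
        finish[step] = start + durations[step]
    return max(finish.values(), default=0)


# Made-up process: the two reviews depend on intake but not on each other.
durations = {"intake": 1, "legal": 8, "security": 6, "sign-off": 1}
depends_on = {
    "legal": ["intake"],
    "security": ["intake"],
    "sign-off": ["legal", "security"],
}
print(sum(durations.values()))                     # 16 (sequential)
print(critical_path_hours(durations, depends_on))  # 10 (parallel)
```

In this sample, shortening the security review would not reduce the parallel total, because the legal review is the one on the critical path.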

### 4. Measure Impact
- Time saved per cycle
- Reduction in error rate
- Cost savings
- Improvement in employee satisfaction
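
Each of these measures can be computed as a difference between the current and future state. This is a minimal sketch, assuming cost savings come only from labor hours at a flat rate and satisfaction is a survey score; the field names, the `measure_impact` helper, and all figures are hypothetical.

```python
def measure_impact(before, after, cycles_per_year, hourly_cost):
    """Compare two process states; positive values mean improvement."""
    # Assumption: only labor hours cost money, so waiting time is excluded.
    labor_saved = before["labor_hours"] - after["labor_hours"]
    return {
        "hours_saved_per_cycle": before["elapsed_hours"] - after["elapsed_hours"],
        # Difference in percentage points, not a relative change.
        "error_points_reduced": before["error_pct"] - after["error_pct"],
        "annual_cost_savings": labor_saved * cycles_per_year * hourly_cost,
        "satisfaction_gain": after["satisfaction"] - before["satisfaction"],
    }


# Made-up figures, for illustration only.
before = {"elapsed_hours": 40, "labor_hours": 6, "error_pct": 20, "satisfaction": 3.5}
after = {"elapsed_hours": 16, "labor_hours": 4, "error_pct": 5, "satisfaction": 4.0}
impact = measure_impact(before, after, cycles_per_year=100, hourly_cost=50)
print(impact["hours_saved_per_cycle"])  # 24
print(impact["annual_cost_savings"])    # 10000
```

Pricing labor hours rather than elapsed hours avoids counting removed queue time as saved wages.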

## Output

Produce a before/after process comparison with specific improvement recommendations, estimated impact, and an implementation plan.
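
The before/after comparison could be rendered as a markdown table. This sketch covers only the comparison, not the recommendations or the plan; the column layout, the `comparison_table` helper, and the metric values are assumptions.

```python
def comparison_table(before, after):
    """Render matching before/after metrics as a markdown table."""
    lines = ["| Metric | Before | After | Change |", "| --- | --- | --- | --- |"]
    # Assumption: both dicts hold the same numeric metrics.
    for metric, old in before.items():
        new = after[metric]
        # The "+" format option prints an explicit sign on the change.
        lines.append(f"| {metric} | {old} | {new} | {new - old:+} |")
    return "\n".join(lines)


# Made-up figures, for illustration only.
table = comparison_table(
    {"Elapsed hours": 40, "Handoffs": 4},
    {"Elapsed hours": 16, "Handoffs": 2},
)
print(table)
# | Metric | Before | After | Change |
# | --- | --- | --- | --- |
# | Elapsed hours | 40 | 16 | -24 |
# | Handoffs | 4 | 2 | -2 |
```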
