---
name: risk-assessment
description: Identify, assess, and mitigate operational risks. Trigger with "what are the risks", "risk assessment", "risk register", "what could go wrong", or when the user is evaluating risks associated with a project, vendor, process, or decision.
---

# Risk Assessment

Systematically identify, assess, and plan mitigations for operational risks.

## Risk Assessment Matrix

Each cell gives the risk level for a likelihood and impact pair.

| Likelihood / Impact | Low Impact | Medium Impact | High Impact |
|---|-----------|---------------|-------------|
| **High Likelihood** | Medium | High | Critical |
| **Medium Likelihood** | Low | Medium | High |
| **Low Likelihood** | Low | Low | Medium |
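
The matrix can be encoded as a lookup table so that every risk is scored the same way. This is a minimal sketch: the cell values come from the table above, while the names `RISK_MATRIX` and `risk_level` and the case-insensitive input handling are illustrative assumptions.

```python
# Hypothetical name. Maps (likelihood, impact) to the level in the table.
RISK_MATRIX = {
    ("High", "Low"): "Medium",
    ("High", "Medium"): "High",
    ("High", "High"): "Critical",
    ("Medium", "Low"): "Low",
    ("Medium", "Medium"): "Medium",
    ("Medium", "High"): "High",
    ("Low", "Low"): "Low",
    ("Low", "Medium"): "Low",
    ("Low", "High"): "Medium",
}


def risk_level(likelihood: str, impact: str) -> str:
    """Hypothetical helper: return the matrix cell for the two ratings."""
    # Assumption: tolerate stray whitespace and any letter case.
    key = (likelihood.strip().title(), impact.strip().title())
    if key not in RISK_MATRIX:
        raise ValueError(f"ratings must be High, Medium, or Low: {key}")
    return RISK_MATRIX[key]


print(risk_level("medium", "high"))  # High
```

An explicit table keeps the code easy to check cell by cell against the matrix, and changing one cell means changing one line.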

## Risk Categories

- **Operational**: Process failures, staffing gaps, system outages
- **Financial**: Budget overruns, vendor cost increases, revenue impact
- **Compliance**: Regulatory violations, audit findings, policy breaches
- **Strategic**: Market changes, competitive threats, technology shifts
- **Reputational**: Customer impact, public perception, partner relationships
- **Security**: Data breaches, access control failures, third-party vulnerabilities

## Risk Register Format

For each risk, document:
- **Description**: What could happen
- **Likelihood**: High / Medium / Low
- **Impact**: High / Medium / Low
- **Risk Level**: Critical / High / Medium / Low, read from the Risk Assessment Matrix using the likelihood and impact ratings
- **Mitigation**: What we're doing to reduce likelihood or impact
- **Owner**: Who is responsible for managing this risk
- **Status**: Open / Mitigated / Accepted / Closed
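
These fields can be sketched as a record that validates its ratings and derives the risk level from the matrix. The `Risk` class, the `as_row` helper, the default `Open` status, and the sample entry are hypothetical; only the field names and allowed values come from this document.

```python
from dataclasses import dataclass

RATINGS = ("Low", "Medium", "High")
STATUSES = ("Open", "Mitigated", "Accepted", "Closed")

# Keys are likelihood; tuple positions follow RATINGS for impact.
LEVELS = {
    "High": ("Medium", "High", "Critical"),
    "Medium": ("Low", "Medium", "High"),
    "Low": ("Low", "Low", "Medium"),
}


@dataclass
class Risk:
    """Hypothetical record for one risk register entry."""

    description: str
    likelihood: str
    impact: str
    mitigation: str
    owner: str
    status: str = "Open"  # Assumption: new entries start as Open.

    def __post_init__(self) -> None:
        # Reject values outside the scales the register allows.
        if self.likelihood not in RATINGS or self.impact not in RATINGS:
            raise ValueError("likelihood and impact must be High, Medium, or Low")
        if self.status not in STATUSES:
            raise ValueError(f"unknown status: {self.status}")

    @property
    def level(self) -> str:
        # Computed on access, so it always reflects the current ratings.
        return LEVELS[self.likelihood][RATINGS.index(self.impact)]

    def as_row(self) -> str:
        """Hypothetical helper: render the entry as a Markdown table row."""
        cells = (self.description, self.likelihood, self.impact, self.level,
                 self.mitigation, self.owner, self.status)
        return "| " + " | ".join(cells) + " |"


# Illustrative entry, not real data.
outage = Risk("System outage", "Medium", "High", "Add failover", "Ops lead")
print(outage.as_row())
# | System outage | Medium | High | High | Add failover | Ops lead | Open |
```

Deriving the level instead of storing it avoids entries whose level disagrees with their likelihood and impact after a re-rating.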

## Output

Produce a prioritized risk register with specific, actionable mitigations. Focus on risks that are controllable and material.
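
One way to prioritize is sketched here, under assumptions this document does not prescribe: "material" means Medium level or above, Closed risks are left out, and a hypothetical `controllable` flag breaks ties within a level. The `prioritize` function and the sample entries are illustrative.

```python
LEVEL_RANK = {"Low": 0, "Medium": 1, "High": 2, "Critical": 3}


def prioritize(risks: list, min_level: str = "Medium") -> list:
    """Hypothetical helper: filter and order register entries."""
    # Assumption: material means at or above min_level, and Closed is dropped.
    material = [
        r for r in risks
        if r["status"] != "Closed"
        and LEVEL_RANK[r["level"]] >= LEVEL_RANK[min_level]
    ]
    # Highest level first; within a level, controllable risks come first
    # because False sorts before True.
    return sorted(
        material,
        key=lambda r: (-LEVEL_RANK[r["level"]], not r["controllable"]),
    )


# Illustrative entries, not real data. "controllable" is an assumed field.
register = [
    {"description": "Vendor cost increase", "level": "Medium",
     "status": "Open", "controllable": True},
    {"description": "Market change", "level": "High",
     "status": "Accepted", "controllable": False},
    {"description": "Staffing gap", "level": "High",
     "status": "Open", "controllable": True},
    {"description": "Past outage", "level": "Critical",
     "status": "Closed", "controllable": True},
    {"description": "Minor process slip", "level": "Low",
     "status": "Open", "controllable": True},
]

print([r["description"] for r in prioritize(register)])
# ['Staffing gap', 'Market change', 'Vendor cost increase']
```

Uncontrollable risks stay visible but rank below controllable ones at the same level. Pass `min_level="Low"` to include every risk that is not Closed.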
