---
name: runbook
description: Create or update an operational runbook for a recurring task or procedure. Use when documenting a task that on-call or ops needs to run repeatably, turning tribal knowledge into exact step-by-step commands, adding troubleshooting and rollback steps to an existing procedure, or writing escalation paths for when things go wrong.
argument-hint: "<process or task name>"
---

# /runbook

> If you see unfamiliar placeholders or need to check which tools are connected, see [CONNECTORS.md](../../CONNECTORS.md).

Create a step-by-step operational runbook for a recurring task or procedure.

## Usage

```
/runbook $ARGUMENTS
```

`$ARGUMENTS` is the name of the process or task to document.

## Output

````markdown
## Runbook: [Task Name]
**Owner:** [Team/Person] | **Frequency:** [Daily/Weekly/Monthly/As Needed]
**Last Updated:** [Date] | **Last Run:** [Date]

### Purpose
[What this runbook accomplishes and when to use it]

### Prerequisites
- [ ] [Access or permission needed]
- [ ] [Tool or system required]
- [ ] [Data or input needed]

### Procedure

#### Step 1: [Name]
```
[Exact command, action, or instruction]
```
**Expected result:** [What should happen]
**If it fails:** [What to do]

#### Step 2: [Name]
```
[Exact command, action, or instruction]
```
**Expected result:** [What should happen]
**If it fails:** [What to do]

### Verification
- [ ] [How to confirm the task completed successfully]
- [ ] [What to check]

### Troubleshooting
| Symptom | Likely Cause | Fix |
|---------|--------------|-----|
| [What you see] | [Why] | [What to do] |

### Rollback
[How to undo this if something goes wrong]

### Escalation
| Situation | Contact | Method |
|-----------|---------|--------|
| [When to escalate] | [Who] | [How to reach them] |

### History
| Date | Run By | Notes |
|------|--------|-------|
| [Date] | [Person] | [Any issues or observations] |
````
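
Because the template has a fixed shape, a draft can be checked against it mechanically. This is a minimal sketch, assuming the runbook is available as a Markdown string that uses the template's heading levels. The section names and step fields come from the template; `lint_runbook` and the sample draft are hypothetical.

```python
import re

# Section headings and per-step fields copied from the template.
REQUIRED_SECTIONS = [
    "Purpose", "Prerequisites", "Procedure", "Verification",
    "Troubleshooting", "Rollback", "Escalation", "History",
]
STEP_FIELDS = ["**Expected result:**", "**If it fails:**"]


def lint_runbook(text: str) -> list[str]:
    """Hypothetical helper: list the template parts missing from a draft."""
    problems = []

    # Level-3 headings are the template's sections.
    headings = set(re.findall(r"^### (.+?)\s*$", text, flags=re.MULTILINE))
    for section in REQUIRED_SECTIONS:
        if section not in headings:
            problems.append(f"missing section: {section}")

    # A step's body runs until the next level-3 or level-4 heading, or end of text.
    steps = re.findall(
        r"^#### (Step \d+)[^\n]*\n(.*?)(?=^#{3,4} |\Z)",
        text,
        flags=re.MULTILINE | re.DOTALL,
    )
    for name, body in steps:
        for field in STEP_FIELDS:
            if field not in body:
                problems.append(f"{name} lacks {field}")
    return problems


# Hypothetical incomplete draft.
draft = (
    "### Purpose\nSync data.\n"
    "### Procedure\n#### Step 1: Dry run\n"
    "**Expected result:** exit code 0\n"
)
print(lint_runbook(draft)[-1])  # Step 1 lacks **If it fails:**
```

The check is line-based, so a line starting with `### ` inside a command block would be misread as a heading. It confirms structure only, not that the steps are correct.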

## If Connectors Available

If **~~knowledge base** is connected:
- Search for an existing runbook to update before creating one from scratch
- Publish the completed runbook to your ops wiki
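
The search for an existing runbook could be as simple as fuzzy title matching. This is a sketch, assuming the page titles have already been fetched from the knowledge base as a list of strings (no connector API is shown). `find_existing_runbooks`, the sample titles, and the 0.6 similarity cutoff are illustrative assumptions.

```python
import difflib


def find_existing_runbooks(task: str, titles: list[str], cutoff: float = 0.6) -> list[str]:
    """Hypothetical helper: return up to three titles similar to the task name."""
    # Compare case-insensitively, but return the titles as originally written.
    by_lower = {title.lower(): title for title in titles}
    matches = difflib.get_close_matches(task.lower(), list(by_lower), n=3, cutoff=cutoff)
    return [by_lower[match] for match in matches]


# Hypothetical titles standing in for knowledge base search results.
titles = ["Nightly data sync", "Rotate TLS certificates", "Database failover"]
print(find_existing_runbooks("nightly data-sync", titles))  # ['Nightly data sync']
```

Treat a match as a candidate to review, not as proof that the page covers the same procedure.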

If **~~ITSM** is connected:
- Link the runbook to related incident types and change requests
- Auto-populate escalation contacts from on-call schedules
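
Populating the Escalation table amounts to joining each situation with whoever is currently on call. This is a minimal sketch, assuming the on-call data has already been fetched into a dictionary keyed by schedule name. The data shapes, schedule names, contacts, and `escalation_table` are hypothetical; only the table layout and placeholders come from the template.

```python
def escalation_table(
    rules: list[tuple[str, str]], on_call: dict[str, tuple[str, str]]
) -> str:
    """Hypothetical helper: render the template's Escalation table.

    rules: (situation, schedule name) pairs.
    on_call: schedule name -> (contact, method); this shape is an assumption.
    """
    lines = ["| Situation | Contact | Method |", "|-----------|---------|--------|"]
    for situation, schedule in rules:
        # Keep the template placeholders when a schedule has no on-call entry.
        contact, method = on_call.get(schedule, ("[Who]", "[How to reach them]"))
        # Escape pipes so cell text cannot split a table column.
        cells = [cell.replace("|", "\\|") for cell in (situation, contact, method)]
        lines.append("| " + " | ".join(cells) + " |")
    return "\n".join(lines)


# Hypothetical inputs.
rules = [("Rollback fails", "ops-primary"), ("Data loss suspected", "dba")]
on_call = {"ops-primary": ("Ops on-call", "Page")}
print(escalation_table(rules, on_call))
```

Leaving the placeholder in place for an unknown schedule makes the gap visible instead of silently dropping the row.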

## Tips

1. **Be painfully specific:** "Run the script" is not a step. "Run `python sync.py --prod --dry-run` from the ops server" is.
2. **Include failure modes:** For each step, state what can go wrong and what to do about it.
3. **Test the runbook:** Have someone unfamiliar with the process follow it, then fix every step where they get stuck.
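
One way to see the first two tips in practice: a step is specific enough when it can be written as an exact command, a checkable expected result, and a failure action. This sketch assumes success means exit code 0 plus an expected string in standard output. `Step`, `run_steps`, and the two stand-in commands are hypothetical.

```python
import subprocess
import sys
from dataclasses import dataclass


@dataclass
class Step:
    """Hypothetical record mirroring one step of the template."""
    name: str
    command: list[str]  # exact command, already split into arguments
    expected: str       # text that must appear in stdout (assumed success check)
    if_it_fails: str    # what the operator should do next


def run_steps(steps: list[Step]) -> list[str]:
    """Run steps in order and stop at the first failure."""
    log = []
    for number, step in enumerate(steps, start=1):
        try:
            result = subprocess.run(step.command, capture_output=True, text=True)
            ok = result.returncode == 0 and step.expected in result.stdout
        except OSError:
            # The command could not be started (for example, a missing executable).
            ok = False
        if not ok:
            log.append(f"Step {number} ({step.name}): FAILED. {step.if_it_fails}")
            break
        log.append(f"Step {number} ({step.name}): ok")
    return log


# Stand-in commands: the first succeeds, the second exits with status 1.
steps = [
    Step("Dry run", [sys.executable, "-c", "print('0 errors')"],
         "0 errors", "Check the prerequisites."),
    Step("Apply", [sys.executable, "-c", "raise SystemExit(1)"],
         "done", "Follow the Rollback section."),
]
print("\n".join(run_steps(steps)))
# Step 1 (Dry run): ok
# Step 2 (Apply): FAILED. Follow the Rollback section.
```

If you cannot fill in all four fields for a step, the step probably needs more detail.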
