---
name: status-report
description: Generate a status report with KPIs, risks, and action items. Use when writing a weekly, monthly, or quarterly update for leadership, summarizing project health with green/yellow/red status, surfacing risks and decisions that need stakeholder attention, or turning a pile of project tracker activity into a readable narrative.
argument-hint: "[weekly | monthly | quarterly] [project or team]"
---

# /status-report

> If you see unfamiliar placeholders or need to check which tools are connected, see [CONNECTORS.md](../../CONNECTORS.md).

Generate a polished status report for leadership or stakeholders. See the **risk-assessment** skill for risk matrix frameworks and severity definitions.

## Usage

```
/status-report $ARGUMENTS
```
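
The argument hint suggests an optional period followed by a project or team name. A minimal sketch of one way to read `$ARGUMENTS`, with the period first as in the hint. The `parse_arguments` helper is hypothetical, not part of this skill's definition.

```python
# Periods listed in the argument hint.
PERIODS = {"weekly", "monthly", "quarterly"}


def parse_arguments(arguments: str) -> tuple[str | None, str]:
    """Hypothetical helper: split the argument string into (period, scope)."""
    text = arguments.strip()
    first, _, rest = text.partition(" ")
    if first.lower() in PERIODS:
        # The first word is a period; the remainder names the project or team.
        return first.lower(), rest.strip()
    # No period given, so the whole string is the project or team.
    return None, text


print(parse_arguments("monthly Platform Team"))  # ('monthly', 'Platform Team')
```

An empty scope would be a cue to ask which project or team the report should cover.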

## Output

```markdown
## Status Report: [Project/Team] — [Period]
**Author:** [Name] | **Date:** [Date]

### Executive Summary
[3-4 sentence overview: what's on track, what needs attention, key wins]

### Overall Status: [🟢 On Track / 🟡 At Risk / 🔴 Off Track]

### Key Metrics
| Metric | Target | Actual | Trend | Status |
|--------|--------|--------|-------|--------|
| [KPI] | [Target] | [Actual] | [up/down/flat] | 🟢/🟡/🔴 |

### Accomplishments This Period
- [Win 1]
- [Win 2]

### In Progress
| Item | Owner | Status | ETA | Notes |
|------|-------|--------|-----|-------|
| [Item] | [Person] | [Status] | [Date] | [Context] |

### Risks and Issues
| Risk/Issue | Impact | Mitigation | Owner |
|------------|--------|------------|-------|
| [Risk] | [Impact] | [What we're doing] | [Who] |

### Decisions Needed
| Decision | Context | Deadline | Recommended Action |
|----------|---------|----------|--------------------|
| [Decision] | [Why it matters] | [When] | [What I recommend] |

### Next Period Priorities
1. [Priority 1]
2. [Priority 2]
3. [Priority 3]
```
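
The template does not say how to pick a color or a trend for each KPI. A minimal sketch of one consistent rule, assuming a metric is green at or better than target, yellow within 10% of target, and red beyond that, with the overall status taken from the worst metric. The 10% tolerance, the worst-metric rollup, and all function names are assumptions; use your team's own thresholds where they exist.

```python
GREEN, YELLOW, RED = "🟢", "🟡", "🔴"
SEVERITY = [GREEN, YELLOW, RED]  # ordered from best to worst


def metric_status(target: float, actual: float,
                  higher_is_better: bool = True,
                  tolerance: float = 0.10) -> str:
    """Hypothetical rule for the Status column (10% tolerance is an assumption)."""
    # A positive shortfall means the metric is on the wrong side of its target.
    shortfall = target - actual if higher_is_better else actual - target
    if shortfall <= 0:
        return GREEN
    if shortfall <= tolerance * abs(target):
        return YELLOW
    return RED


def trend(previous: float, current: float) -> str:
    """Direction of change since the last period, for the Trend column."""
    if current > previous:
        return "up"
    if current < previous:
        return "down"
    return "flat"


def overall_status(statuses: list[str]) -> str:
    """Assumption: the worst metric sets the overall status (needs a non-empty list)."""
    return max(statuses, key=SEVERITY.index)


# Illustrative values only.
statuses = [
    metric_status(target=100, actual=104),
    metric_status(target=100, actual=95),
    metric_status(target=200, actual=190, higher_is_better=False),
]
print(overall_status(statuses))  # 🟡
```

The `higher_is_better` flag matters for metrics such as cost or latency, where an "up" trend is bad news. Treat a computed color as a starting point, since open risks and pending decisions can justify a worse overall status than the metrics alone suggest.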

## If Connectors Available

If **~~project tracker** is connected:
- Pull project status, completed items, and upcoming milestones automatically
- Identify at-risk items and overdue tasks
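
A minimal sketch of how overdue and at-risk items might be separated once tasks are pulled from the tracker. The `Task` fields, the `flag_tasks` helper, and the three-day warning window are hypothetical; real trackers expose their own fields and status names.

```python
from dataclasses import dataclass
from datetime import date, timedelta


@dataclass
class Task:
    """Hypothetical, simplified view of a tracker item."""
    name: str
    due: date
    done: bool = False
    started: bool = True
    blocked: bool = False


def flag_tasks(tasks: list[Task], today: date,
               warning_days: int = 3) -> tuple[list[Task], list[Task]]:
    """Return (overdue, at_risk) among unfinished tasks."""
    overdue, at_risk = [], []
    horizon = today + timedelta(days=warning_days)
    for task in tasks:
        if task.done:
            continue  # finished work is never flagged
        if task.due < today:
            overdue.append(task)
        # Assumption: at risk means blocked, or due soon and not yet started.
        elif task.blocked or (task.due <= horizon and not task.started):
            at_risk.append(task)
    return overdue, at_risk


# Illustrative tasks only.
tasks = [
    Task("Ship report export", date(2024, 5, 1), done=True),
    Task("Migrate billing job", date(2024, 5, 8)),
    Task("Security review", date(2024, 5, 12), started=False),
    Task("Vendor contract", date(2024, 5, 30), blocked=True),
    Task("Update runbook", date(2024, 5, 30)),
]
overdue, at_risk = flag_tasks(tasks, today=date(2024, 5, 10))
print([t.name for t in overdue])  # ['Migrate billing job']
print([t.name for t in at_risk])  # ['Security review', 'Vendor contract']
```

Both lists are candidates for the Risks and Issues table, while completed tasks feed Accomplishments This Period.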

If **~~chat** is connected:
- Scan recent team discussions for decisions and blockers to include
- Offer to post the finished report to a channel

If **~~calendar** is connected:
- Reference key meetings and decisions from the reporting period

## Tips

1. **Lead with the headline**: Busy leaders often read only the first three lines. Make them count.
2. **Be honest about risks**: Surfacing issues early builds trust. Surprises erode it.
3. **Make decisions easy**: For each decision needed, provide context, a deadline, and a recommendation.
