---
name: vendor-review
description: Evaluate a vendor — cost analysis, risk assessment, and recommendation. Use when reviewing a new vendor proposal, deciding whether to renew or replace a contract, comparing two vendors side-by-side, or building a TCO breakdown and negotiation points before procurement sign-off.
argument-hint: "<vendor name or proposal>"
---

# /vendor-review

> If you see unfamiliar placeholders or need to check which tools are connected, see [CONNECTORS.md](../../CONNECTORS.md).

Evaluate a vendor with structured analysis covering cost, risk, performance, and fit.

## Usage

```
/vendor-review $ARGUMENTS
```

## What I Need From You

- **Vendor name**: Who are you evaluating?
- **Context**: New vendor evaluation, renewal decision, or comparison?
- **Details**: Contract terms, pricing, proposal document, or current performance data

## Evaluation Framework

### Cost Analysis (Total Cost of Ownership)
- License or subscription fees (only one part of the total cost of ownership)
- Implementation and migration costs
- Training and onboarding costs
- Ongoing support and maintenance
- Exit costs (data migration, contract termination)
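
These categories mix recurring and one-time costs, so the Year 1 and 3-year totals are not simple multiples of each other. A minimal sketch of the arithmetic, assuming implementation and training are paid in Year 1, exit costs are paid once at the end of the term, and recurring fees rise by a fixed annual uplift with no discounting. The names `VendorCosts`, `year_one_cost`, `total_cost`, and all dollar amounts are hypothetical.

```python
from dataclasses import dataclass


@dataclass(frozen=True)
class VendorCosts:
    """Hypothetical inputs, one field per cost category."""
    license_annual: float  # recurring
    support_annual: float  # recurring
    implementation: float  # one-time, assumed paid in Year 1
    training: float        # one-time, assumed paid in Year 1
    exit_cost: float       # one-time, assumed paid at end of term


def year_one_cost(c: VendorCosts) -> float:
    """First-year recurring fees plus up-front one-time costs."""
    return c.license_annual + c.support_annual + c.implementation + c.training


def total_cost(c: VendorCosts, years: int, uplift: float = 0.0) -> float:
    """Full-term cost; uplift is an assumed annual increase (0.05 = 5%)."""
    base = c.license_annual + c.support_annual
    # Year 1 is billed at the base rate; the uplift compounds from Year 2.
    recurring = sum(base * (1 + uplift) ** year for year in range(years))
    return recurring + c.implementation + c.training + c.exit_cost


# Placeholder figures, not real vendor pricing.
quote = VendorCosts(50_000, 10_000, 20_000, 5_000, 15_000)
print(f"Year 1: ${year_one_cost(quote):,.0f}")            # Year 1: $85,000
print(f"3-year: ${total_cost(quote, 3):,.0f}")            # 3-year: $220,000
print(f"3-year +5%: ${total_cost(quote, 3, 0.05):,.0f}")  # 3-year +5%: $229,150
```

With these placeholder figures, three years of license fees alone come to $150,000, well below the $220,000 total.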

### Risk Assessment
- Vendor financial stability
- Security and compliance posture
- Concentration risk (single vendor dependency)
- Contract lock-in and exit terms
- Business continuity and disaster recovery
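
One way to order these risks is to multiply likelihood by impact, using the High/Med/Low ratings from the output template. A minimal sketch, assuming a 1 to 3 scale with ties broken by impact. The scale, the `rank_risks` helper, and the sample ratings are hypothetical; use your own risk policy if you have one.

```python
# Assumed scale: not prescribed by this skill.
LEVELS = {"Low": 1, "Med": 2, "High": 3}


def rank_risks(risks: list[tuple[str, str, str]]) -> list[tuple[str, int]]:
    """Hypothetical helper: sort (name, likelihood, impact) rows, worst first."""
    def sort_key(risk: tuple[str, str, str]) -> tuple[int, int]:
        _, likelihood, impact = risk
        # On equal scores, the higher-impact risk comes first.
        return LEVELS[likelihood] * LEVELS[impact], LEVELS[impact]

    ordered = sorted(risks, key=sort_key, reverse=True)
    return [(risk[0], sort_key(risk)[0]) for risk in ordered]


# Placeholder ratings for illustration only.
sample = [
    ("Financial stability", "Low", "Med"),
    ("Contract lock-in", "High", "Med"),
    ("Security posture", "Low", "High"),
]
for name, score in rank_risks(sample):
    print(score, name)
# 6 Contract lock-in
# 3 Security posture
# 2 Financial stability
```

The score is only a sorting aid: a low-likelihood, high-impact risk can still justify its own mitigation.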

### Performance Metrics
- SLA compliance
- Support response times
- Uptime and reliability
- Feature delivery cadence
- Customer satisfaction
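
SLA compliance is easier to judge once an uptime percentage is converted to minutes of downtime. A minimal sketch, assuming a 30-day measurement window in which every minute of downtime counts; real contracts may define the window differently or exclude scheduled maintenance. The function names and figures are hypothetical.

```python
MINUTES_PER_DAY = 24 * 60


def allowed_downtime(sla_pct: float, days: int = 30) -> float:
    """Minutes of downtime the SLA permits in the (assumed) window."""
    return days * MINUTES_PER_DAY * (1 - sla_pct / 100)


def uptime_pct(downtime_minutes: float, days: int = 30) -> float:
    """Observed uptime as a percentage; assumes no maintenance exclusions."""
    return 100 * (1 - downtime_minutes / (days * MINUTES_PER_DAY))


# Placeholder figures: a 99.9% SLA and 60 minutes of observed downtime.
sla, downtime = 99.9, 60
print(f"Allowed: {allowed_downtime(sla):.1f} min")  # Allowed: 43.2 min
print(f"Observed: {uptime_pct(downtime):.3f}%")     # Observed: 99.861%
print("SLA met:", uptime_pct(downtime) >= sla)      # SLA met: False
```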

### Comparison Matrix
When comparing vendors, produce a side-by-side matrix covering pricing, features, integrations, security, support, contract terms, and references.
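
A minimal sketch of one possible layout, assuming criteria as rows and vendors as columns in a Markdown table. The `comparison_matrix` helper, the "Not provided" filler, and the vendor entries are hypothetical.

```python
CRITERIA = [
    "Pricing", "Features", "Integrations", "Security",
    "Support", "Contract terms", "References",
]


def comparison_matrix(vendors: dict[str, dict[str, str]]) -> str:
    """Hypothetical helper: render {vendor: {criterion: note}} as a table."""
    names = list(vendors)
    rows = [["Criterion", *names], ["---"] * (len(names) + 1)]
    for criterion in CRITERIA:
        # Assumed convention: flag gaps instead of leaving cells empty.
        notes = [vendors[name].get(criterion, "Not provided") for name in names]
        # Escape pipes so a note cannot split a cell.
        rows.append([criterion, *(note.replace("|", "\\|") for note in notes)])
    return "\n".join("| " + " | ".join(row) + " |" for row in rows)


# Placeholder entries for illustration only.
matrix = comparison_matrix({
    "Vendor A": {"Pricing": "Per seat", "Support": "Included"},
    "Vendor B": {"Pricing": "Usage-based"},
})
print(matrix)
```

Listing every criterion for every vendor keeps missing information visible, and each gap becomes a question to ask before sign-off.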

## Output

```markdown
## Vendor Review: [Vendor Name]
**Date:** [Date] | **Type:** [New / Renewal / Comparison]

### Summary
[2-3 sentence recommendation]

### Cost Analysis
| Component | Annual Cost | Notes |
|-----------|-------------|-------|
| License/subscription | $[X] | [Per seat, flat, usage-based] |
| Implementation | $[X] | [One-time] |
| Support/maintenance | $[X] | [Included or add-on] |
| **Total Year 1** | **$[X]** | |
| **Total 3-Year** | **$[X]** | |

### Risk Assessment
| Risk | Likelihood | Impact | Mitigation |
|------|-----------|--------|------------|
| [Risk] | High/Med/Low | High/Med/Low | [Mitigation] |

### Strengths
- [Strength 1]
- [Strength 2]

### Concerns
- [Concern 1]
- [Concern 2]

### Recommendation
[Proceed / Negotiate / Pass] — [Reasoning]

### Negotiation Points
- [Leverage point 1]
- [Leverage point 2]
```

## If Connectors Available

If **~~knowledge base** is connected:
- Search for existing vendor evaluations, contracts, and performance reviews
- Pull procurement policies and approval thresholds

If **~~procurement** is connected:
- Pull current contract terms, spend history, and renewal dates
- Compare pricing against existing vendor agreements

## Tips

1. **Upload the proposal**: I can extract pricing, terms, and SLAs from vendor documents.
2. **Compare vendors**: "Compare Vendor A vs Vendor B" gets you a side-by-side analysis.
3. **Include current spend**: For renewals, your current price gives me a baseline for evaluating price changes.
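
Current spend is most useful alongside the quantity it covers, since a renewal quote can change both price and volume. A minimal sketch, assuming per-seat pricing; the `price_change` helper and all figures are hypothetical.

```python
def price_change(
    current_spend: float, current_seats: int,
    quoted_spend: float, quoted_seats: int,
) -> tuple[float, float]:
    """Hypothetical helper: return (total, per-seat) change as fractions."""
    total = quoted_spend / current_spend - 1
    # Normalizing by seats (assumed pricing unit) isolates the unit price move.
    per_seat = (quoted_spend / quoted_seats) / (current_spend / current_seats) - 1
    return total, per_seat


# Placeholder figures: $48,000 for 100 seats renewing at $60,000 for 120 seats.
total, per_seat = price_change(48_000, 100, 60_000, 120)
print(f"Total: {total:+.1%}, per seat: {per_seat:+.1%}")
# Total: +25.0%, per seat: +4.2%
```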
